# Claude for Healthcare

One plugin for healthcare work: skills for payer, provider, pharma, and general engineering tasks, plus preconfigured MCP servers. Skills load only when relevant, so installing the whole bundle adds little overhead.

## Quick start

Run these inside Claude Code; they are slash commands, not shell commands:

```bash
/plugin marketplace add anthropics/healthcare
/plugin install healthcare@healthcare
```

## What's inside

<!-- generated:skills:begin -->
| Skill | What it does |
|---|---|
| clinical-note-extract | Extract structured data from clinical notes with span-level provenance and null-safety. |
| clinical-trial-protocol | Generate clinical trial protocols for medical devices or drugs. |
| contracts | Answer a question across a corpus of contract documents with verified citations. |
| doc-extract | Extract plain text from a document file - PDF, DOCX, XLSX, PPTX, RTF, or plain text/markdown/HTML. |
| fhir | Connect to a hospital's FHIR R4 server (Epic, Oracle Health/Cerner, MEDITECH, athenahealth, or any SMART-on-FHIR endpoint), pull a patient's clinical data and notes, and extract structured findings. |
| fhir-developer | FHIR API development guide for building healthcare endpoints. |
| fraud-detection | Screen a Medicare/Medicaid claims corpus for fraud, waste, and abuse and produce ranked, fully-cited investigation referrals for an SIU / program-integrity team. |
| icd10-cm | Extract billable ICD-10-CM diagnosis codes from a clinical note the way a professional coder builds the claim. |
| prior-auth | Automate payer review of prior authorization (PA) requests. |
| procedure-coding | Assign CPT and HCPCS Level II procedure codes from clinical documentation the way a professional coder builds the claim. |
<!-- generated:skills:end -->

## Connected MCP servers

The plugin's `.mcp.json` references the servers below. Those with a URL are hosted and need no setup; the rest ship with the plugin and run locally over stdio:

<!-- generated:servers:begin -->
| Server | URL |
|--------|-----|
| CMS Coverage | https://hcls.mcp.claude.com/cms_coverage/mcp |
| ICD10 Codes | https://hcls.mcp.claude.com/icd10_codes/mcp |
| NPI Registry | https://hcls.mcp.claude.com/npi_registry/mcp |
| Clinical Trials | https://hcls.mcp.claude.com/clinical_trials/mcp |
| PubMed | https://pubmed.mcp.claude.com/mcp |
| Contracts Analyzer | bundled with the plugin (local stdio) |
| FHIR | bundled with the plugin (local stdio) |
<!-- generated:servers:end -->
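
To show how the two kinds of server differ, here is a minimal sketch of one hosted entry and one local stdio entry. It uses the usual `mcpServers` layout and is not a copy of the plugin's actual `.mcp.json`. The URL comes from the table, and the `fhir` key, the `node` command, and the script path come from the FHIR server's README; the function name `print_mcp_config` and the `cms-coverage` key are the example's own.

```bash
# Hypothetical helper: prints an illustrative .mcp.json, not the shipped one.
# The key "cms-coverage" is a placeholder. The URL is from the server table;
# the "fhir" key, "node" command, and script path are from the FHIR server's README.
print_mcp_config() {
  cat <<'EOF'
{
  "mcpServers": {
    "cms-coverage": {
      "type": "http",
      "url": "https://hcls.mcp.claude.com/cms_coverage/mcp"
    },
    "fhir": {
      "type": "stdio",
      "command": "node",
      "args": ["${CLAUDE_PLUGIN_ROOT}/servers/fhir/src/index.mjs"]
    }
  }
}
EOF
}

print_mcp_config
```

A hosted entry points to a URL, while a stdio entry names a process for the client to launch on your machine.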

## Layout

```
healthcare/
├── .claude-plugin/marketplace.json
├── plugins/healthcare/        # the plugin: skills/ · agents/ · workflows/ · .mcp.json
├── servers/                   # customer-hosted MCP server source (npx/uvx runnable)
└── managed-agents/            # agent.yaml templates for the Managed Agents API
```

- `plugins/healthcare/skills/`: procedures Claude reads.
- `plugins/healthcare/agents/`: specialists for narrow judgments.
- `plugins/healthcare/workflows/`: pipeline jobs run via `/workflows`.
- Servers for customer-private data (FHIR, claims feeds) will live in `servers/` as runnable packages.
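
As a quick way to explore this layout from a local checkout, the sketch below lists the skills in the plugin. It assumes each skill is a subdirectory of `skills/` containing a `SKILL.md` file; the function name `list_skills` is hypothetical.

```bash
# Hypothetical helper: prints one skill name per line.
# Assumption: each skill lives at <plugin-dir>/skills/<name>/SKILL.md.
list_skills() {
  for manifest in "$1"/skills/*/SKILL.md; do
    # An unmatched glob stays literal, so skip anything that is not a file.
    [ -f "$manifest" ] || continue
    # The skill name is the directory that holds the manifest.
    basename "$(dirname "$manifest")"
  done
}

# Run from the repository root.
list_skills plugins/healthcare
```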

## Migrating from v1

The v1 per-skill and per-server plugins (`prior-auth-review`, `fhir-developer`, `clinical-trial-protocol`, `cms-coverage`, `icd10-codes`, `npi-registry`, `pubmed`) remain installable as deprecated aliases that resolve to the single `healthcare` plugin. Switch to `healthcare@healthcare`; the aliases will be removed in a future release.
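
One way to plan the switch is sketched below: given the names of your installed plugins, it prints the slash commands to run and changes nothing itself. It assumes the aliases were installed from the `healthcare` marketplace and that `/plugin uninstall <name>@<marketplace>` removes them; the function name `migration_steps` is hypothetical.

```bash
# Hypothetical helper: prints slash commands, does not execute them.
# Assumptions: aliases came from the "healthcare" marketplace, and
# "/plugin uninstall <name>@<marketplace>" is the removal command.
migration_steps() {
  for name in "$@"; do
    case "$name" in
      # Only the deprecated v1 aliases are uninstalled; other names are ignored.
      prior-auth-review|fhir-developer|clinical-trial-protocol|cms-coverage|icd10-codes|npi-registry|pubmed)
        echo "/plugin uninstall ${name}@healthcare"
        ;;
    esac
  done
  # The single plugin replaces every alias.
  echo "/plugin install healthcare@healthcare"
}

migration_steps prior-auth-review pubmed
# /plugin uninstall prior-auth-review@healthcare
# /plugin uninstall pubmed@healthcare
# /plugin install healthcare@healthcare
```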

## License

Provided under Anthropic's terms of service.
